# SessionStore reference adapters

> **Reference implementations. Not published to npm, not maintained as production code.**

Reference [`SessionStore`](https://www.npmjs.com/package/@anthropic-ai/claude-agent-sdk)
implementations for S3, Redis, and Postgres. Copy the adapter you need into
your project, install its backend client, and pass the store to
`query({ options: { sessionStore } })`.

These adapters live under `examples/` so the SDK package stays free of
heavyweight optional dependencies. They are not part of the published
`@anthropic-ai/claude-agent-sdk` package and are not built or tested by this
repository's CI. Each adapter passes the 14-contract conformance suite in
[`shared/conformance.ts`](shared/conformance.ts).

| Adapter | Backend client | Unit tests | Live tests |
| --- | --- | --- | --- |
| [`s3/`](s3/) | `@aws-sdk/client-s3` | in-process mock | env-gated (`SESSION_STORE_S3_*`) |
| [`redis/`](redis/) | `ioredis` | in-process mock | env-gated (`SESSION_STORE_REDIS_URL`) |
| [`postgres/`](postgres/) | `pg` | constructor only | env-gated (`SESSION_STORE_POSTGRES_URL`) |

## Layout

Each adapter is a self-contained package:

```
{s3,redis,postgres}/
  src/{Backend}SessionStore.ts   # the adapter — copy this into your project
  src/index.ts
  test/                          # unit + env-gated live conformance
  demo.ts                        # runnable query() + resume round-trip
  package.json
  tsconfig.json
shared/
  conformance.ts                 # 14-contract behavioral suite
```

## Running an example

```bash
cd examples/session-stores/redis
npm install                # or: bun install
npm test                   # mock-backed unit tests, no Redis needed

# live conformance (requires a real backend)
docker run -d -p 6379:6379 redis:7-alpine
SESSION_STORE_REDIS_URL=redis://localhost:6379/0 npm run test:live

# end-to-end demo against the SDK (requires ANTHROPIC_API_KEY)
SESSION_STORE_REDIS_URL=redis://localhost:6379/0 npm run demo
```

The S3 and Postgres directories follow the same pattern — see each `demo.ts`
header for the corresponding `docker run` and env vars.

## Validating your own adapter

When you copy an adapter into your project (or write a new one), use the
vendored conformance harness to verify that it satisfies the protocol's
behavioral contracts. The harness works with `bun:test`, Vitest, Jest, or
`node:test`; pass in your runner's `test` function.

```typescript
import { describe, test } from 'vitest'
import { foldSessionSummary } from '@anthropic-ai/claude-agent-sdk'
import { runSessionStoreConformance } from './conformance.ts'
import { MyStore } from './MyStore.ts' // placeholder: your adapter

describe('MyStore', () => {
  runSessionStoreConformance(async () => new MyStore(/* fresh isolated state */), {
    test,
    foldSessionSummary, // only needed if MyStore implements listSessionSummaries
  })
})
```

The factory must return a fresh, isolated store on every call (e.g. unique
table name, key prefix, or bucket prefix).
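One way to get that isolation is to generate a new namespace per call. This is
a minimal sketch: `isolatedFactory` and the `conf_` naming pattern are
hypothetical, not part of the harness.

```typescript
let factoryCalls = 0

// Hypothetical helper: wraps a constructor so each call gets its own namespace.
function isolatedFactory<T>(
  build: (namespace: string) => T | Promise<T>,
): () => Promise<T> {
  return async (): Promise<T> => {
    // The counter separates calls within a run; the random part makes
    // collisions between runs unlikely.
    const random = Math.random().toString(36).slice(2, 8)
    // Only [a-z0-9_], so the value is usable as a table name or key prefix.
    return build(`conf_${factoryCalls++}_${random}`)
  }
}
```

For Redis, `isolatedFactory(ns => new RedisSessionStore({ client, prefix: ns }))`
could be passed as the harness's first argument. Cleaning up the namespaces
afterwards is left to your test teardown.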

Checks for optional methods your adapter doesn't implement pass without testing
anything, so a green run says nothing about those methods. None of the example
adapters implements `listSessionSummaries`.

## Production checklist

These adapters are reference code. Before running one in production, work
through the relevant items below.

### All adapters

- The conformance suite checks *correctness*, not *resilience*. Load-test
  your adapter at your expected throughput.
- `append()` failures are logged and surfaced as a stream error message; they
  never block the conversation. Monitor for these errors so that entries
  missing from the store don't go unnoticed.
- The SDK never deletes from your store unless you call `deleteSession()` and
  your adapter implements `delete()`. Retention is your responsibility:
  implement TTL, lifecycle policies, or scheduled cleanup according to your
  compliance requirements.
- Local-disk transcripts under `CLAUDE_CONFIG_DIR` are swept independently by
  the CLI's `cleanupPeriodDays` setting.
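To monitor `append()` failures at the source, you could wrap the method before
handing the store to the SDK. The sketch below assumes only that `append()`
returns a promise that rejects on failure; `monitorAppend` and `onFailure` are
hypothetical names.

```typescript
// Assumption: append() is async and rejects when the write fails.
type HasAppend = { append: (...args: any[]) => Promise<unknown> }

// Hypothetical helper: patches the instance in place and returns it.
function monitorAppend<S extends HasAppend>(
  store: S,
  onFailure: (error: unknown) => void,
): S {
  const target: HasAppend = store
  const original = target.append.bind(store)
  target.append = async (...args: any[]) => {
    try {
      return await original(...args)
    } catch (error) {
      onFailure(error) // e.g. increment a metric or page an on-call channel
      throw error // rethrow so the SDK still sees the failure
    }
  }
  return store
}
```

Rethrowing matters: swallowing the error would hide the failure from the SDK's
own logging and stream error message.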

### S3

- Required IAM actions on the bucket/prefix: `s3:PutObject`, `s3:GetObject`,
  `s3:ListBucket`, `s3:DeleteObject`.
- Part-file ordering uses the **client-side wall clock**. Multiple writer
  instances with clock skew >1s may produce out-of-order `load()` results. Use
  NTP or a single writer per session.
- Consider S3 lifecycle policies for retention.
- For sessions with >1000 part files, `load()` paginates correctly, but latency
  grows linearly with the number of parts; consider periodic compaction.
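The four IAM actions attach to two different resources: `s3:ListBucket` to the
bucket, the rest to objects. A minimal policy sketch for keys that start with
`{prefix}` (`sessionStorePolicy` is a hypothetical helper):

```typescript
// Hypothetical helper. Keys start with {prefix}{projectKey}/{sessionId}/.
function sessionStorePolicy(bucket: string, prefix: string) {
  return {
    Version: '2012-10-17',
    Statement: [
      {
        // Listing is a bucket-level action, narrowed by the s3:prefix key.
        Effect: 'Allow',
        Action: ['s3:ListBucket'],
        Resource: `arn:aws:s3:::${bucket}`,
        Condition: { StringLike: { 's3:prefix': [`${prefix}*`] } },
      },
      {
        // Read, write, and delete are object-level actions.
        Effect: 'Allow',
        Action: ['s3:PutObject', 's3:GetObject', 's3:DeleteObject'],
        Resource: `arn:aws:s3:::${bucket}/${prefix}*`,
      },
    ],
  }
}

console.log(JSON.stringify(sessionStorePolicy('my-claude-sessions', 'transcripts'), null, 2))
```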

### Redis

- Set `maxmemory-policy noeviction` (or use a dedicated DB) — eviction will
  silently drop session data.
- Lists are unbounded; implement TTL via `EXPIRE` in a subclass if needed.
- Redis Cluster: keys with the same `{projectKey}:{sessionId}` prefix should
  hash to the same slot — wrap in `{...}` hash tags if using Cluster.
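To check a key layout offline, you can compute slots yourself: Redis Cluster
uses CRC16 (XMODEM) modulo 16384 over the hash tag, or over the whole key when
there is no tag. In this sketch, `keySlot` and the sample keys (`proj`, `s1`)
are illustrative, and tagging on `projectKey` is a suggestion rather than what
the adapter does out of the box.

```typescript
// CRC16/XMODEM: polynomial 0x1021, initial value 0.
function crc16(bytes: Uint8Array): number {
  let crc = 0
  for (const byte of bytes) {
    crc ^= byte << 8
    for (let bit = 0; bit < 8; bit++) {
      crc = (crc & 0x8000 ? (crc << 1) ^ 0x1021 : crc << 1) & 0xffff
    }
  }
  return crc
}

// Hashes the text between the first '{' and the next '}' if it is non-empty,
// otherwise the whole key.
function keySlot(key: string): number {
  const start = key.indexOf('{')
  const end = start === -1 ? -1 : key.indexOf('}', start + 1)
  const hashed = end > start + 1 ? key.slice(start + 1, end) : key
  return crc16(new TextEncoder().encode(hashed)) % 16384
}

// Hypothetical keys: the literal braces tag the project key.
const tagged = [
  'transcripts:{proj}:s1',
  'transcripts:{proj}:s1:__subkeys',
  'transcripts:{proj}:__sessions',
]
console.log(new Set(tagged.map(keySlot)).size) // 1: all three share a slot
```

The trade-off is that every session of a project lands on one shard.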

### Postgres

- Size the `pg.Pool` for expected concurrent sessions; don't share a pool
  with request-handler code that holds connections.
- `jsonb` reorders object keys. This is contract-safe (the SDK never
  byte-compares entries), but don't byte-compare them in your own code.
- Add a retention job
  (`DELETE FROM claude_session_entries WHERE created_at < ...`); otherwise the
  table grows without bound.
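A per-row `created_at` cutoff also removes the oldest entries of sessions that
are still active. One alternative, sketched here against the
`claude_session_entries` table, deletes a session only when its newest entry is
older than the cutoff. `pruneIdleSessions` and `Queryable` are hypothetical
names; a `pg.Pool` fits the interface.

```typescript
// Hypothetical minimal view of a pg Pool or Client.
interface Queryable {
  query(text: string, values: unknown[]): Promise<{ rowCount: number | null }>
}

// Deletes all rows (main and subagent) of sessions idle for `idleDays` days.
async function pruneIdleSessions(db: Queryable, idleDays: number): Promise<number> {
  const result = await db.query(
    `DELETE FROM claude_session_entries e
     USING (
       SELECT project_key, session_id
       FROM claude_session_entries
       GROUP BY project_key, session_id
       HAVING MAX(created_at) < NOW() - make_interval(days => $1::int)
     ) idle
     WHERE e.project_key = idle.project_key AND e.session_id = idle.session_id`,
    [idleDays],
  )
  return result.rowCount ?? 0 // number of rows removed
}
```

The subquery scans the whole table, so schedule it off-peak on large installs.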

---

## S3 — `s3/src/S3SessionStore.ts`

Stores transcripts as JSONL part files:

```
s3://{bucket}/{prefix}{projectKey}/{sessionId}/part-{epochMs13}-{rand6}.jsonl
```

Each `append()` writes a new part; `load()` lists, sorts, and concatenates
them.

```typescript
import { S3Client } from '@aws-sdk/client-s3'
import { query } from '@anthropic-ai/claude-agent-sdk'
import { S3SessionStore } from './S3SessionStore.js'

const store = new S3SessionStore({
  bucket: 'my-claude-sessions',
  prefix: 'transcripts',
  client: new S3Client({ region: 'us-east-1' }),
})

for await (const message of query({
  prompt: 'Hello!',
  options: { sessionStore: store },
})) {
  if (message.type === 'result' && message.subtype === 'success') {
    console.log(message.result)
  }
}
```
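A fixed-width timestamp makes lexicographic order match time order. A minimal
sketch with a `Map` standing in for the bucket; the helper names are not the
adapter's code.

```typescript
// rand6 is the random suffix of the part name.
function partName(nowMs: number, rand6: string): string {
  const ms = String(nowMs).padStart(13, '0') // fixed width keeps string sort chronological
  return `part-${ms}-${rand6}.jsonl`
}

// One JSON document per line.
function encodePart(entries: unknown[]): string {
  return entries.map((entry) => JSON.stringify(entry) + '\n').join('')
}

// List, sort by name, then concatenate the parsed lines.
function assemble(parts: Map<string, string>): unknown[] {
  return [...parts.keys()].sort().flatMap((part) =>
    parts
      .get(part)!
      .split('\n')
      .filter((line) => line !== '')
      .map((line) => JSON.parse(line)),
  )
}

const bucket = new Map<string, string>()
bucket.set(partName(2000, 'aaaaaa'), encodePart([{ n: 3 }]))
bucket.set(partName(1000, 'bbbbbb'), encodePart([{ n: 1 }, { n: 2 }]))
console.log(JSON.stringify(assemble(bucket))) // [{"n":1},{"n":2},{"n":3}]
```

In this sketch, two parts written in the same millisecond are ordered only by
their random suffix.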

### Live S3 end-to-end

```bash
docker run -d -p 9000:9000 minio/minio server /data
docker run --rm --network host minio/mc \
  sh -c 'mc alias set local http://localhost:9000 minioadmin minioadmin && mc mb local/test'

cd examples/session-stores/s3
npm install
SESSION_STORE_S3_ENDPOINT=http://localhost:9000 \
SESSION_STORE_S3_BUCKET=test \
SESSION_STORE_S3_ACCESS_KEY=minioadmin \
SESSION_STORE_S3_SECRET_KEY=minioadmin \
  npm run test:live
```

---

## Redis — `redis/src/RedisSessionStore.ts`

Backed by [`ioredis`](https://github.com/redis/ioredis).

```typescript
import Redis from 'ioredis'
import { query } from '@anthropic-ai/claude-agent-sdk'
import { RedisSessionStore } from './RedisSessionStore.js'

const store = new RedisSessionStore({
  client: new Redis({ host: 'localhost', port: 6379 }),
  prefix: 'transcripts',
})

for await (const message of query({
  prompt: 'Hello!',
  options: { sessionStore: store },
})) {
  if (message.type === 'result' && message.subtype === 'success') {
    console.log(message.result)
  }
}
```

### Key scheme

```
{prefix}:{projectKey}:{sessionId}             list   — main transcript entries (JSON each)
{prefix}:{projectKey}:{sessionId}:{subpath}   list   — subagent transcript entries
{prefix}:{projectKey}:{sessionId}:__subkeys   set    — subpaths under this session
{prefix}:{projectKey}:__sessions              zset   — sessionId → mtime(ms)
```

Each `append()` is an `RPUSH` plus an index update in a single `MULTI`;
`load()` is `LRANGE 0 -1`.
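Put together, the commands for one `append()` might look like the sketch below.
It assumes main-transcript writes update `__sessions` and subagent writes
update `__subkeys`; `appendCommands` and `TranscriptKey` are hypothetical names.

```typescript
// Hypothetical key shape, mirroring the placeholders in the key scheme.
interface TranscriptKey {
  projectKey: string
  sessionId: string
  subpath?: string
}

// Builds the command list to run inside one MULTI.
function appendCommands(
  prefix: string,
  key: TranscriptKey,
  entries: unknown[],
  nowMs: number,
): string[][] {
  if (entries.length === 0) return [] // RPUSH needs at least one value
  const project = `${prefix}:${key.projectKey}`
  const session = `${project}:${key.sessionId}`
  const values = entries.map((entry) => JSON.stringify(entry))
  // Assumption: each kind of write updates exactly one index.
  if (key.subpath === undefined) {
    return [
      ['rpush', session, ...values],
      ['zadd', `${project}:__sessions`, String(nowMs), key.sessionId],
    ]
  }
  return [
    ['rpush', `${session}:${key.subpath}`, ...values],
    ['sadd', `${session}:__subkeys`, key.subpath],
  ]
}
```

`ioredis` accepts such a list as `client.multi(commands).exec()`, so no other
client's command runs between the list write and the index update.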

### Live Redis end-to-end

```bash
docker run -d -p 6379:6379 redis:7-alpine
cd examples/session-stores/redis
npm install
SESSION_STORE_REDIS_URL=redis://localhost:6379/0 npm run test:live
```

---

## Postgres — `postgres/src/PostgresSessionStore.ts`

Backed by [`pg`](https://node-postgres.com/).

```typescript
import { Pool } from 'pg'
import { query } from '@anthropic-ai/claude-agent-sdk'
import { PostgresSessionStore } from './PostgresSessionStore.js'

const pool = new Pool({ connectionString: process.env.DATABASE_URL })
const store = new PostgresSessionStore({ pool })
await store.ensureSchema() // idempotent CREATE TABLE IF NOT EXISTS

for await (const message of query({
  prompt: 'Hello!',
  options: { sessionStore: store },
})) {
  if (message.type === 'result' && message.subtype === 'success') {
    console.log(message.result)
  }
}
```

### Schema

One row per transcript entry; `id` (a `BIGSERIAL`) orders entries within a
`(project_key, session_id, subpath)` key:

```sql
CREATE TABLE claude_session_entries (
  id          BIGSERIAL PRIMARY KEY,
  project_key TEXT NOT NULL,
  session_id  TEXT NOT NULL,
  subpath     TEXT,               -- NULL = main transcript
  entry       JSONB NOT NULL,
  created_at  TIMESTAMPTZ NOT NULL DEFAULT NOW()
);
CREATE INDEX claude_session_entries_key_idx
  ON claude_session_entries (project_key, session_id, subpath, id);
```

`append()` is a single multi-row `INSERT`; `load()` is
`SELECT entry ... ORDER BY id`.
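Both statements can be built as parameterized queries. This is a sketch against
the schema above, not the adapter's exact SQL; `buildInsert` and `buildLoad`
are hypothetical helpers whose result can be passed to `pool.query()`.

```typescript
type Statement = { text: string; values: unknown[] }

// Hypothetical: one INSERT, one row per entry. Assumes entries is non-empty.
function buildInsert(
  projectKey: string,
  sessionId: string,
  subpath: string | null,
  entries: unknown[],
): Statement {
  // $1..$3 are shared by every row; entries start at $4.
  const rows = entries.map((_, i) => `($1, $2, $3, $${i + 4}::jsonb)`)
  return {
    text:
      'INSERT INTO claude_session_entries (project_key, session_id, subpath, entry) ' +
      `VALUES ${rows.join(', ')}`,
    values: [projectKey, sessionId, subpath, ...entries.map((e) => JSON.stringify(e))],
  }
}

// Hypothetical: `subpath = NULL` never matches, so the main transcript needs IS NULL.
function buildLoad(projectKey: string, sessionId: string, subpath: string | null): Statement {
  const match = subpath === null ? 'subpath IS NULL' : 'subpath = $3'
  return {
    text:
      'SELECT entry FROM claude_session_entries ' +
      `WHERE project_key = $1 AND session_id = $2 AND ${match} ORDER BY id`,
    values: subpath === null ? [projectKey, sessionId] : [projectKey, sessionId, subpath],
  }
}
```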

### JSONB key ordering

Entries are stored as `jsonb`, which **reorders object keys** on read-back.
This is explicitly allowed by the `SessionStore` contract — `load()` requires
*deep-equal*, not *byte-equal*, returns. If you need byte-stable storage,
switch the column to `json` (preserves text as-is) or `text`.
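If your own code compares or hashes entries, one option is to serialize with
sorted keys first. The sketch below shows the difference; `canonical` and the
sample entry are hypothetical.

```typescript
type Json = null | boolean | number | string | Json[] | { [key: string]: Json }

// Hypothetical helper: JSON text with object keys sorted at every depth.
// Array order is preserved because it is significant.
function canonical(value: Json): string {
  if (Array.isArray(value)) return `[${value.map(canonical).join(',')}]`
  if (value !== null && typeof value === 'object') {
    const fields = Object.keys(value)
      .sort()
      .map((key) => `${JSON.stringify(key)}:${canonical(value[key])}`)
    return `{${fields.join(',')}}`
  }
  return JSON.stringify(value)
}

const written: Json = { type: 'user', id: 'e1' }
const readBack: Json = { id: 'e1', type: 'user' } // same data, keys reordered

console.log(JSON.stringify(written) === JSON.stringify(readBack)) // false
console.log(canonical(written) === canonical(readBack)) // true
```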

### Live Postgres end-to-end

There is no in-process Postgres mock comparable to `ioredis-mock`, so the
Postgres conformance tests run **live-only**. They skip automatically unless
`SESSION_STORE_POSTGRES_URL` is set:

```bash
docker run -d -p 5432:5432 -e POSTGRES_PASSWORD=postgres postgres:16-alpine
cd examples/session-stores/postgres
npm install
SESSION_STORE_POSTGRES_URL=postgresql://postgres:postgres@localhost:5432/postgres \
  npm run test:live
```

Each run creates a random-suffixed table and `DROP`s it on teardown.

---

## Resume

All three adapters support resume the same way:

```typescript
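import { query } from '@anthropic-ai/claude-agent-sdk'

// `store` is any of the three adapters, constructed as in its own section
for await (const message of query({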
  prompt: 'Continue where we left off',
  options: {
    sessionStore: store,
    resume: 'previous-session-id',
  },
})) {
  // ...
}
```
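The ID passed to `resume` has to be captured from an earlier run. A minimal
sketch, assuming the `result` message carries a `session_id` field (check the
SDK types for your version); `captureSessionId` is a hypothetical helper.

```typescript
// Assumption: result messages expose `session_id`.
type StreamMessage = { type: string; session_id?: string }

// Hypothetical helper: consumes the whole stream and returns the session ID
// from the last result message, or undefined if none arrived.
async function captureSessionId(
  messages: AsyncIterable<StreamMessage>,
): Promise<string | undefined> {
  let sessionId: string | undefined
  for await (const message of messages) {
    if (message.type === 'result') sessionId = message.session_id
  }
  return sessionId
}
```

For example, save the value of
`await captureSessionId(query({ prompt: 'Hello!', options: { sessionStore: store } }))`
and pass it as `resume` on the next call.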
